Choosing the right agentic coding solution

When evaluating agentic coding solutions for code modernization, organizations must assess the capabilities that determine whether a tool can handle the complexity of real-world legacy systems.

Deep codebase awareness

Effective agentic coding tools understand and navigate complex codebases without extensive manual setup. They should discover project structure, dependencies and architectural patterns automatically, then use that knowledge to make consistent changes across many files. Advanced tools like Claude Code can trace execution paths through multiple files and frameworks, follow how a change propagates through a system and identify its potential impact before it becomes a problem.
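
One way to picture change propagation is as a walk over a reverse dependency graph. The following is a minimal sketch, assuming a flat Python project that uses only absolute imports. The module names and helper functions are hypothetical, and this is not how Claude Code or any other specific tool performs the analysis.

```python
import ast
from collections import defaultdict, deque


def imported_modules(source: str) -> set[str]:
    """Return module names referenced by absolute import statements."""
    names = set()
    for node in ast.walk(ast.parse(source)):
        if isinstance(node, ast.Import):
            names.update(alias.name for alias in node.names)
        elif isinstance(node, ast.ImportFrom) and node.level == 0 and node.module:
            names.add(node.module)
    return names


def impacted_by(changed: str, sources: dict[str, str]) -> set[str]:
    """Return every project module that directly or transitively imports `changed`."""
    # Reverse the edges: map each module to the modules that import it.
    dependents = defaultdict(set)
    for module, source in sources.items():
        for name in imported_modules(source):
            if name in sources:  # ignore standard library and third-party imports
                dependents[name].add(module)

    # Breadth-first search; `seen` keeps import cycles from looping forever.
    seen = set()
    queue = deque([changed])
    while queue:
        for module in dependents[queue.popleft()]:
            if module != changed and module not in seen:
                seen.add(module)
                queue.append(module)
    return seen


# Hypothetical project: module name mapped to its source text.
project = {
    "db": "import sqlite3",
    "orders": "import db",
    "billing": "from orders import total",
    "reports": "import csv",
}
print(sorted(impacted_by("db", project)))  # ['billing', 'orders']
```

The billing module never imports db directly, yet a change to db can still reach it through orders. Transitive effects like this are easy to miss when files are edited one at a time.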

Working with all your tools

Agentic coding solutions must fit into existing development workflows and toolchains. Version control systems, testing frameworks, build tools and deployment pipelines should work with AI assistance without changes to established processes. Integration should also reach beyond development tools to the entire software delivery lifecycle, connecting with project management, testing and monitoring systems so that AI assistance enhances existing workflows rather than disrupting them.
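
In practice, this can be as simple as running an agent's changes through the checks the team already trusts. Here is a minimal sketch, assuming each check is a command that signals failure with a nonzero exit code. The run_checks helper is hypothetical, and the two commands are stand-ins for a project's real build and test commands.

```python
import subprocess
import sys


def run_checks(checks, cwd=None):
    """Run (name, command) pairs in order and stop at the first failure."""
    results = []
    for name, command in checks:
        proc = subprocess.run(command, cwd=cwd, capture_output=True, text=True)
        results.append({
            "name": name,
            "passed": proc.returncode == 0,
            # Captured output can be handed back to the agent as feedback.
            "output": proc.stdout + proc.stderr,
        })
        if proc.returncode != 0:
            return False, results
    return True, results


# Assumption: these stand-ins replace the project's real build and test commands.
checks = [
    ("build", [sys.executable, "-c", "print('build ok')"]),
    ("tests", [sys.executable, "-c", "raise SystemExit('1 test failed')"]),
]
accepted, results = run_checks(checks)
print(accepted)  # False
```

Because the gate depends only on exit codes, the same commands serve developers, CI pipelines and the agent.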

Running anywhere: flexible deployment

Enterprise development teams need flexible deployment options. Tools must work interactively in the terminal, integrate with IDEs and run as headless CLI tools for automation. Solutions like Claude Code integrate with popular development environments, including Visual Studio Code, JetBrains IDEs and Neovim. Cloud-based and local deployment options let organizations adopt AI assistance within their own security requirements and infrastructure constraints.
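
Headless operation means a script can supply a prompt, pipe in context and parse a structured result with no one at the keyboard. The sketch below assumes the Claude Code CLI is installed as claude and that its -p and --output-format json options behave as documented; confirm them against the version you have installed. The helper functions, prompt and timeout are hypothetical.

```python
import json
import shlex
import subprocess


def build_command(prompt: str, executable: str = "claude") -> list[str]:
    """Assemble a non-interactive invocation that requests JSON output."""
    # Assumption: -p and --output-format match the installed CLI version.
    return [executable, "-p", prompt, "--output-format", "json"]


def run_headless(command: list[str], piped_input: str = "", timeout: int = 600):
    """Run the command, feed it text on stdin and parse its stdout as JSON."""
    proc = subprocess.run(
        command,
        input=piped_input,
        capture_output=True,
        text=True,
        timeout=timeout,  # keep a stalled job from blocking the pipeline
        check=True,       # raise CalledProcessError on a nonzero exit code
    )
    return json.loads(proc.stdout)


command = build_command("Summarize this diff")
print(shlex.join(command))
# claude -p 'Summarize this diff' --output-format json
```

A CI job could pass the output of git diff to run_headless as the piped input and let the step fail if the command exits with an error.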

Secure by design

With enterprise-grade security, code and queries go directly to AI models over encrypted APIs without passing through intermediary servers. Tools should show their work, presenting planned changes and requesting approval before modifying code. Comprehensive audit trails and role-based access controls help teams meet governance and compliance requirements. Integration with secure enterprise cloud AI platforms, including Amazon Bedrock and Google Vertex AI, adds flexibility while maintaining security standards.
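
Approval prompts, role checks and audit trails can be combined into a single gate in front of every edit. This is a minimal sketch under simplifying assumptions: files live in an in-memory dictionary, the audit trail is a list, and the role names, permissions and function names are hypothetical rather than taken from any product.

```python
import difflib
from datetime import datetime, timezone

# Hypothetical role-based access control table.
ROLE_PERMISSIONS = {"maintainer": {"edit"}, "viewer": set()}


def apply_change(files, path, new_text, user, role, approve, audit_log):
    """Apply an edit only if the role allows it and the reviewer approves the diff."""
    diff = "".join(difflib.unified_diff(
        files[path].splitlines(keepends=True),
        new_text.splitlines(keepends=True),
        fromfile=f"a/{path}",
        tofile=f"b/{path}",
    ))

    if "edit" not in ROLE_PERMISSIONS.get(role, set()):
        outcome = "denied"    # unknown roles get no permissions
    elif not approve(diff):
        outcome = "rejected"  # the reviewer saw the diff and declined
    else:
        files[path] = new_text
        outcome = "applied"

    # Record every attempt, including those that changed nothing.
    audit_log.append({
        "time": datetime.now(timezone.utc).isoformat(),
        "user": user,
        "role": role,
        "path": path,
        "outcome": outcome,
        "diff": diff,
    })
    return outcome


files = {"config.py": "TIMEOUT = 30\n"}
audit_log = []
# The lambdas stand in for an interactive approval prompt.
for role, approve in [("viewer", lambda diff: True),
                      ("maintainer", lambda diff: False),
                      ("maintainer", lambda diff: True)]:
    apply_change(files, "config.py", "TIMEOUT = 60\n", "dev1", role, approve, audit_log)

print([entry["outcome"] for entry in audit_log])  # ['denied', 'rejected', 'applied']
```

A production system would take roles from an identity provider and write the log to append-only storage.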

Advanced features

Effective agentic coding solutions rest on three essential technical components: memory systems that maintain context across long-running projects, function capabilities that execute complex transformations and connections to external tools through open standards like the Model Context Protocol (MCP). Modernization work depends on all three together: memory tracks what has been done, functions make the changes and tool connections reach the systems around the code.
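
The sketch below puts the three components side by side. It borrows the JSON-RPC 2.0 message shapes that MCP uses for tools/list and tools/call, but it is not a working MCP server: the initialization handshake, transport and input validation are left out. The rename_symbol tool and the list used as memory are hypothetical.

```python
import json
import re

memory = []  # Hypothetical memory: notes that persist across tool calls.


def rename_symbol(source: str, old: str, new: str) -> str:
    """Hypothetical transformation: whole-word textual rename, not syntax-aware."""
    result, count = re.subn(rf"\b{re.escape(old)}\b", lambda match: new, source)
    memory.append(f"renamed {old} to {new} ({count} replaced)")
    return result


TOOLS = {
    "rename_symbol": {
        "handler": rename_symbol,
        "description": "Rename an identifier in a source string.",
        "inputSchema": {
            "type": "object",
            "properties": {key: {"type": "string"} for key in ("source", "old", "new")},
            "required": ["source", "old", "new"],
        },
    },
}


def handle(message: str) -> str:
    """Answer one JSON-RPC request for tool discovery or tool execution."""
    request = json.loads(message)
    response = {"jsonrpc": "2.0", "id": request["id"]}
    if request["method"] == "tools/list":
        response["result"] = {"tools": [
            {"name": name, "description": tool["description"],
             "inputSchema": tool["inputSchema"]}
            for name, tool in TOOLS.items()
        ]}
    elif request["method"] == "tools/call":
        params = request["params"]
        tool = TOOLS.get(params["name"])
        if tool is None:
            response["error"] = {"code": -32602, "message": "Unknown tool"}
        else:
            text = tool["handler"](**params.get("arguments", {}))
            response["result"] = {"content": [{"type": "text", "text": text}],
                                  "isError": False}
    else:
        response["error"] = {"code": -32601, "message": "Method not found"}
    return json.dumps(response)


reply = json.loads(handle(json.dumps({
    "jsonrpc": "2.0", "id": 1, "method": "tools/call",
    "params": {"name": "rename_symbol",
               "arguments": {"source": "x = getTotal()",
                             "old": "getTotal", "new": "get_total"}},
})))
print(reply["result"]["content"][0]["text"])  # x = get_total()
print(memory)  # ['renamed getTotal to get_total (1 replaced)']
```

Because each tool publishes a name, a description and an input schema, an agent can discover new tools at run time instead of relying on a custom integration for each one.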