Chapter 07

Getting started with code modernization

Successful code modernization requires more than technical expertise: it demands strategic planning and an honest assessment of organizational capabilities. Before starting a transformation initiative, organizations must understand their current state, available resources and potential roadblocks so that modernization delivers meaningful business value rather than additional technical debt.

Assessing organizational readiness

Organizations considering code modernization should evaluate their current situation across several key dimensions to determine whether the investment will deliver sufficient value. As a rule of thumb, when a team spends more than 40% of its time on maintenance rather than new feature development, modernization could dramatically improve its productivity. The difficulty of hiring and onboarding engineers for legacy technologies is another signal: when recruiting takes months and new hires require extensive training on obsolete languages, the cost of maintaining the status quo often exceeds the cost of modernizing.
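
The 40% rule of thumb is easy to check against time-tracking data. Here is a minimal sketch, assuming engineering hours are already grouped by category; the category names, the choice of which ones count as maintenance, and the hours themselves are all hypothetical.

```python
# Assumption: these hypothetical categories are the ones counted as maintenance.
MAINTENANCE_CATEGORIES = {"bug_fix", "incident", "patching"}
THRESHOLD = 0.40  # the 40% rule of thumb


def maintenance_share(hours_by_category: dict[str, float]) -> float:
    """Return the fraction of recorded hours spent on maintenance work."""
    total = sum(hours_by_category.values())
    if total == 0:
        raise ValueError("no hours recorded")
    maintenance = sum(
        hours
        for category, hours in hours_by_category.items()
        if category in MAINTENANCE_CATEGORIES
    )
    return maintenance / total


# Illustrative numbers only, not real data.
quarter = {"bug_fix": 300, "incident": 120, "patching": 80, "feature": 500}
share = maintenance_share(quarter)
print(f"{share:.0%} maintenance; above threshold: {share > THRESHOLD}")
# prints "50% maintenance; above threshold: True"
```

The result depends heavily on how work is categorized, so it helps to agree on the categories before running the numbers.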

Choosing the right implementation approach

Organizations beginning their modernization journey should first assess their testing and validation capabilities. Those with comprehensive unit tests or evaluation suites can verify that modernized code remains functionally equivalent to the legacy system. Teams without existing tests should identify critical modules and, before attempting migration, work with domain experts (we recommend a professional services partner) to build test suites with AI assistance. Claude Code can accelerate test creation by analyzing existing code to infer expected behaviors and edge cases.
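
One common way to check functional equivalence when no tests exist is a characterization test: record what the legacy code returns today, then require the new code to reproduce it. The sketch below assumes the legacy routine can be called as a pure function; both late-fee functions, their rules and the chosen inputs are hypothetical.

```python
import json
from typing import Callable


def legacy_late_fee(days_late: int) -> int:
    """Hypothetical legacy rule: 500 cents on day 1, +25 per extra day, capped at 2000."""
    if days_late <= 0:
        return 0
    return min(500 + 25 * (days_late - 1), 2000)


def modern_late_fee(days_late: int) -> int:
    """Hypothetical rewrite that should behave identically."""
    return 0 if days_late <= 0 else min(475 + 25 * days_late, 2000)


def record_baseline(legacy: Callable[[int], int], inputs: list[int]) -> str:
    """Capture legacy outputs as JSON so they can be stored with the test suite."""
    return json.dumps([{"input": x, "expected": legacy(x)} for x in inputs])


def find_regressions(candidate: Callable[[int], int], baseline: str) -> list[dict]:
    """Return every recorded case where the candidate disagrees with the baseline."""
    return [
        case
        for case in json.loads(baseline)
        if candidate(case["input"]) != case["expected"]
    ]


# Inputs cluster around the rule boundaries: zero days and the fee cap at day 61.
baseline = record_baseline(legacy_late_fee, [-1, 0, 1, 2, 60, 61, 62, 365])
print(find_regressions(modern_late_fee, baseline))  # prints []
```

A baseline captures current behavior, including any bugs, so domain experts still need to decide which recorded results are intended.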

Development teams can also build confidence and experience by starting with non-critical modules or systems that have few dependencies. This iterative approach allows organizations to refine their modernization practices before tackling core business systems. Success in early projects builds organizational support and provides concrete examples of delivered value that justify larger investments.
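
One simple way to shortlist starting points is to exclude critical modules and rank the rest by how many dependencies touch them in either direction. This is a sketch under the assumption that a dependency map already exists; the module names, the critical set and the coupling measure are hypothetical.

```python
from collections import Counter

# Hypothetical map: module -> modules it depends on.
DEPENDS_ON = {
    "ledger": set(),
    "tax_calc": set(),
    "billing": {"ledger", "tax_calc"},
    "batch_reports": {"ledger"},
    "partner_export": {"billing", "ledger", "tax_calc"},
}
CRITICAL = {"ledger", "billing"}  # assumption: chosen with domain experts


def pilot_candidates(depends_on: dict[str, set[str]], critical: set[str]) -> list[str]:
    """Return non-critical modules, least coupled first (ties broken by name)."""
    # Count how many modules depend on each module (incoming edges).
    dependents = Counter(dep for deps in depends_on.values() for dep in deps)

    def coupling(module: str) -> int:
        # Outgoing plus incoming dependencies.
        return len(depends_on[module]) + dependents[module]

    candidates = (m for m in depends_on if m not in critical)
    return sorted(candidates, key=lambda m: (coupling(m), m))


print(pilot_candidates(DEPENDS_ON, CRITICAL))
# prints ['batch_reports', 'tax_calc', 'partner_export']
```

Counting incoming dependencies matters because a module that depends on nothing can still be risky to change if many others call it.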

Building momentum through phases

The journey from initial pilot to enterprise-wide transformation typically follows a predictable pattern that organizations can plan around. This phased approach allows teams to build confidence and expertise while minimizing risk. See below for an example:

Example phased modernization timeline
TimelinePhase and activities
Weeks 1-2Focus on identifying a low-risk, high-visibility legacy system that can demonstrate modernization value while building organizational confidence. Target systems like batch reporting modules, standalone calculation engines, or peripheral integration services—complex enough to showcase AI capabilities but isolated enough that issues won’t impact core operations. During this phase, conduct code archaeology: analyze program flows, map data dependencies, and document business rules embedded in legacy subroutines.
Weeks 3-4Deploy Claude Code to analyze legacy code and demonstrate modernization potential. AI agents read through legacy programs, extracting business logic and documenting hidden dependencies. Generate initial code translations to Java or Python, create data flow diagrams, and identify technical debt patterns. Build a proof of concept that modernizes a critical subroutine or calculation routine, showing side-by-side execution with identical outputs. This phase reveals complexities like implicit precision handling and undocumented business rules—providing crucial insights for production migration.
Weeks 5-8Complete the first full system migration from on-premise servers to cloud. AI agents handle code translation while preserving exact business logic, generate comprehensive test suites covering edge cases found in production data, create API wrappers for gradual transition, and produce documentation explaining every transformation decision. Implement parallel run capabilities where modernized code operates alongside legacy systems, comparing outputs for validation. Address challenges like binary-to-structured data format conversions, sequential to relational data transformations, and procedural subroutine reimplementation as modern services. By week 8, achieve production cutover with the legacy system decommissioned.
Month 3+Expand modernization efforts based on proven patterns. Teams tackle increasingly complex systems—core actuarial engines, real-time risk modeling platforms, integrated policy calculation systems. AI agents now work with accumulated knowledge: reusing proven conversion patterns, identifying common anti-patterns before they cause issues, and suggesting architectural improvements beyond mere translation. Establish a modernization factory approach: parallel teams working on different systems, shared libraries of conversion utilities, automated testing frameworks, and continuous knowledge capture.
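
The phase in weeks 3-4 is where issues like implicit precision handling are revealed, and the parallel runs in weeks 5-8 compare outputs for validation. As a minimal sketch, assume a hypothetical legacy interest routine that silently truncates to the cent and a first translation that rounds instead; the function names and sample records are invented for illustration.

```python
from decimal import ROUND_DOWN, ROUND_HALF_UP, Decimal

CENT = Decimal("0.01")


def legacy_interest(balance: Decimal, rate: Decimal) -> Decimal:
    """Hypothetical legacy behavior: extra digits are truncated, not rounded."""
    return (balance * rate).quantize(CENT, rounding=ROUND_DOWN)


def modern_interest(balance: Decimal, rate: Decimal) -> Decimal:
    """Hypothetical first translation: rounds half up, a subtle behavior change."""
    return (balance * rate).quantize(CENT, rounding=ROUND_HALF_UP)


def parallel_run(legacy, modern, records):
    """Run both versions, serve the legacy result, and collect disagreements."""
    served, mismatches = [], []
    for args in records:
        expected = legacy(*args)
        try:
            actual = modern(*args)
        except Exception as exc:  # a crash in new code is logged as a mismatch
            actual = exc
        if actual != expected:
            mismatches.append((args, expected, actual))
        served.append(expected)  # legacy stays the source of truth until cutover
    return served, mismatches


# Illustrative records only.
records = [
    (Decimal("1000.00"), Decimal("0.05")),
    (Decimal("199.99"), Decimal("0.035")),
]
served, mismatches = parallel_run(legacy_interest, modern_interest, records)
for (balance, rate), expected, actual in mismatches:
    print(f"balance={balance} legacy={expected} modern={actual}")
# prints "balance=199.99 legacy=6.99 modern=7.00"
```

Because the legacy output is what gets served, a one-cent discrepancy like this shows up in the mismatch log rather than in a customer’s account.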

Treating AI like a thought partner

Modern AI tools excel when engaged as thought partners in architectural discussions, not just as code generators. Agentic coding tools like Claude Code are particularly strong at teaching concepts, debugging complex issues, and supporting long-form thinking about system design. They walk developers through the reasoning behind architectural decisions, helping teams understand not just what changes to make but why those changes improve the system. They also enable newer developers to architect systems and perform modernizations without an expert-level understanding of the codebase, so every team member can contribute meaningfully.

As teams work with agentic coding tools like Claude Code, they also benefit from automatic edge case discovery and test generation that improve quality while reducing manual burden. The ability to quickly explore design alternatives helps teams make better architectural decisions by evaluating multiple approaches and understanding their trade-offs before committing to implementation.
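
To make edge case discovery concrete, here is a small sketch of one classic technique, boundary-value analysis: find the constants a routine compares against and test just below, at and just above each one. It is not a description of how Claude Code works internally, and the discount routine and helper names are hypothetical.

```python
import ast

# Hypothetical routine whose branch thresholds we want to probe.
SOURCE = """
def discount(quantity):
    if quantity >= 100:
        return 10
    if quantity >= 10:
        return 5
    return 0
"""


def comparison_constants(source: str) -> set[int]:
    """Collect integer literals that appear directly in comparisons."""
    constants = set()
    for node in ast.walk(ast.parse(source)):
        if isinstance(node, ast.Compare):
            for operand in [node.left, *node.comparators]:
                # type(...) is int excludes True and False, which subclass int.
                if isinstance(operand, ast.Constant) and type(operand.value) is int:
                    constants.add(operand.value)
    return constants


def boundary_inputs(source: str) -> list[int]:
    """Return values one below, equal to, and one above each threshold."""
    return sorted({c + d for c in comparison_constants(source) for d in (-1, 0, 1)})


print(boundary_inputs(SOURCE))  # prints [9, 10, 11, 99, 100, 101]
```

These inputs would catch a translation that turns `>=` into `>`. The sketch misses negative literals and thresholds stored in variables or configuration, which still need review.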

The modernization maturity model

Organizations typically progress through four distinct levels of modernization maturity, each building the capabilities needed for the next. Understanding these levels helps organizations assess their current state and chart a path toward more effective modernization practices. See below for an example:

Example modernization maturity model
Maturity level: Characteristics

Ad hoc: Legacy systems are addressed only when failures, retiring programmers, or regulatory deadlines force the issue. Teams scramble to decode undocumented code and patch 30-year-old systems. No documentation, test suites, or transition plans exist. Knowledge lives solely in retiring experts’ heads. Technical debt compounds as teams add workarounds to avoid touching core legacy code.

Planned: Annual projects target specific systems, though selection reflects politics more than business value. Teams plan modernization initiatives with budgets and timelines, but efforts remain siloed and each project reinvents the wheel. Basic legacy inventories exist (lines of code, age, criticality) without sophisticated ROI analysis. Some automated conversion tools help, but humans still manually verify most translations.

Systematic: Dedicated teams follow standardized processes with clear metrics. Living inventories track technical debt scores and modernization readiness. AI tools continuously analyze legacy code, documenting business rules and suggesting refactoring. Established playbooks guide common patterns such as batch-to-streaming conversion and monolith decomposition. Automated testing ensures compatibility. Every subroutine is documented and every dependency is mapped.

Optimized: AI agents proactively scan systems and generate modernization proposals with ROI analysis. Claude reads legacy code, understands its intent and automatically creates cloud-native microservices with full test coverage. Modernization runs continuously in the background, for example by removing dead code, optimizing queries and refactoring to modern frameworks. When regulations change, AI automatically generates compliance updates. Humans focus on strategy while AI handles routine transformations.
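
The mapped dependencies of the Systematic level are what make background tasks like dead code removal practical at the Optimized level. As a rough sketch, assuming a single Python module whose top-level functions call each other directly by name, functions that cannot be reached from known entry points can be flagged as candidates. The sample module and its entry point are hypothetical.

```python
import ast

# Hypothetical module to scan.
SOURCE = """
def nightly_job():
    return post_entries(load_accounts())

def load_accounts():
    return []

def post_entries(accounts):
    return len(accounts)

def y2k_patch():
    return old_rate_table()

def old_rate_table():
    return {}
"""


def unreachable_functions(source: str, entry_points: set[str]) -> list[str]:
    """Return top-level functions not reachable from any entry point."""
    # Build a call graph: function name -> names it calls directly.
    calls = {
        fn.name: {
            node.func.id
            for node in ast.walk(fn)
            if isinstance(node, ast.Call) and isinstance(node.func, ast.Name)
        }
        for fn in ast.parse(source).body
        if isinstance(fn, ast.FunctionDef)
    }
    # Depth-first traversal from the entry points; built-ins like len are skipped.
    reached, stack = set(), list(entry_points)
    while stack:
        name = stack.pop()
        if name in calls and name not in reached:
            reached.add(name)
            stack.extend(calls[name])
    return sorted(calls.keys() - reached)


print(unreachable_functions(SOURCE, {"nightly_job"}))
# prints ['old_rate_table', 'y2k_patch']
```

Walking from entry points catches `old_rate_table`, which has a caller but only a dead one. Dynamic dispatch, callbacks and external schedulers are invisible to this scan, so its results are review candidates rather than safe deletions.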

Resources & next steps

Technical leaders ready to begin their modernization journey can find guidance and support in the following resources:

Detailed information about Claude Code and its capabilities for code modernization.

Technical documentation covering implementation patterns, best practices and integration guides.

How Anthropic teams use Claude Code, which shows how Anthropic employees across functions use Claude Code to refactor code, debug systems and handle other critical engineering tasks.

With agentic coding tools at your fingertips, turning legacy codebases from technical debt into a strategic advantage has never been more achievable.

Reach out to Anthropic’s Sales team to learn more.

Getting started with code modernization - The code modernization playbook | Claude by Anthropic