Modernize – or get left behind

IT and engineering organizations are at a crossroads.

Maintain legacy systems or upgrade them. Keep the lights on or allocate precious engineering resources to migrating your codebase to Python or Java. Stick with your battle-tested monolith or take on the complex work of decomposing it into microservices.

With a never-ending list of new features to build and stakeholders to appease, it can be nearly impossible to find the time or resources to future-proof your codebase. But choosing not to re-architect your stack costs more than the ongoing maintenance of technical debt: it fundamentally threatens your company’s competitive advantage.

You know code modernization is the way forward, but all too often the short-term cost of delaying more pressing projects is too steep.

The good news? You don’t have to choose between code modernization and shipping your next great feature. Enter: agentic code modernization.

The case for agentic code modernization

Agentic code modernization goes beyond simple language migration; it fundamentally changes how organizations build, maintain, and evolve their software systems.

Recent advances in agentic coding tools enable development teams to tackle modernization projects once deemed too complex, risky, or resource-intensive. These tools embed powerful coding models directly into development workflows, providing deep codebase awareness and the ability to securely edit files and run commands in existing development environments.

The emergence of tools like Claude Code, which uses advanced coding models such as Sonnet 4 and Opus 4.1, marks a paradigm shift in how organizations approach legacy system transformation. These tools understand context across entire codebases, preserve critical business logic during migrations, and generate comprehensive documentation where none previously existed.

This playbook offers actionable strategies for identifying high-ROI modernization opportunities that align with your business objectives. Technical leaders will learn how to build compelling business cases that secure executive buy-in and funding by quantifying both the cost of inaction and the value of transformation.

Let’s dive in.