5 min read

Real-world code modernization use cases

Code modernization removes the technical barriers that keep organizations from delivering new customer experiences and operational improvements. Here are four real-world use cases teams can apply today with agentic coding tools like Claude Code.

Language migration

Agentic coding tools help organizations carry out complex language migrations, preserving business logic while gaining the benefits of a modern language. For example:

  • Banks can migrate transaction processing systems from C to Java, enabling cloud deployment.
  • VB6 applications can be rewritten in C#/.NET to support web interfaces.
  • Data processing pipelines can move from Perl scripts to Python frameworks that integrate with modern data science tools.
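
One common way to check that business logic survived a migration is a parity test: feed the same inputs to the old and new implementations and compare the results. Here is a minimal sketch. The fee rule, function names and inputs are all hypothetical, and in practice the legacy side would usually be a call to the old binary or a file of its recorded outputs.

```python
def find_mismatches(legacy, migrated, cases):
    """Return (input, legacy_result, migrated_result) for every disagreement."""
    mismatches = []
    for case in cases:
        old, new = legacy(case), migrated(case)
        if old != new:
            mismatches.append((case, old, new))
    return mismatches


# Hypothetical rule: a 2% fee in cents, capped at 500 cents.
def legacy_fee(amount_cents):
    # Integer division drops fractional cents, as C integer math does here.
    return min(amount_cents * 2 // 100, 500)


def migrated_fee(amount_cents):
    # A plausible translation slip: rounds to the nearest cent instead.
    return min(round(amount_cents * 0.02), 500)


cases = [0, 1000, 1090, 25000, 1000000]
print(find_mismatches(legacy_fee, migrated_fee, cases))  # [(1090, 21, 22)]
```

Only one input exposes the rounding difference, which is why the case list should include boundary values and samples of real traffic rather than round numbers alone.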

Sample Scenario: An insurance company used Claude Code to migrate its C-based claims processing system to Java. The team began by having Claude analyze the existing architecture, and Claude produced detailed diagrams that revealed hidden dependencies and business logic.

/* Original C Claims Processing */
#include <stdio.h>
#include <string.h>

#define APPROVED 'A'
#define DENIED 'D'
#define PENDING 'P'

typedef struct {
    int         claim_id;
    char        policy_number[11];
    double      claim_amount;
    double      deductible;
    double      coverage_limit;
    char
} ClaimRecord;

int main() {
    ClaimRecord claim;

    read_claim (&claim);
    validate_claim (&claim);
    calculate_payout (&claim);
    update_status (&claim);

    return 0;
}

Translation to Java, facilitated by Claude Code:

// Migrated Java implementation with modern patterns
@Service
@Transactional
public class ClaimProcessingService {

  @Data
  @Builder
  public static class ClaimRecord {
    private Long claimId;
    private String policyNumber;
    private BigDecimal claimAmount;
    private BigDecimal deductible;
    private BigDecimal coverageLimit;
    private ClaimStatus approvalStatus;
  }

    public ClaimRecord processClaim(ClaimRecord claim) {
// Preserved business logic with enhanced error handling

    validateClaim(claim);
    calculatePayout(claim);
    updateClaimStatus(claim);

// Modern additions: async processing, event publishing
    publishClaimEvent(claim);
    return claimRepository.save(claim);
  }
}
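
The Java version stores money as BigDecimal where the C struct used double. The sketch below illustrates why that matters, using Python's Decimal as a stand-in for BigDecimal. The payout rule (claim amount minus deductible, floored at zero and capped at the coverage limit) and the half-up rounding are assumptions for illustration, not the insurer's actual logic.

```python
from dataclasses import dataclass
from decimal import ROUND_HALF_UP, Decimal

CENT = Decimal("0.01")


@dataclass(frozen=True)
class ClaimRecord:
    claim_amount: Decimal
    deductible: Decimal
    coverage_limit: Decimal


def calculate_payout(claim):
    # Assumed rule: subtract the deductible, never go negative, cap at the limit.
    after_deductible = max(claim.claim_amount - claim.deductible, Decimal("0"))
    payout = min(after_deductible, claim.coverage_limit)
    # Assumed policy: round half up to whole cents.
    return payout.quantize(CENT, rounding=ROUND_HALF_UP)


# Binary floating point cannot represent most decimal fractions exactly.
print(1000.10 - 1000.00 == 0.10)  # False

claim = ClaimRecord(Decimal("1000.10"), Decimal("1000.00"), Decimal("5000.00"))
print(calculate_payout(claim))  # 0.10
```

Because the two number types can disagree in the last digits, it helps to agree on a rounding rule before comparing old and new payouts.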

Platform modernization

Agentic coding solutions enable teams to transform legacy platforms into modern, scalable architectures. For example:

  • Scheduled processing scripts convert to serverless functions that scale automatically based on demand.
  • On-premises systems migrate to Kubernetes clusters that provide resilience through container orchestration.
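
A typical first step in moving a scheduled script to a serverless function is to pull the per-record logic out of the loop so that a batch job and an event handler can both call it. This is a minimal sketch with an in-memory dictionary standing in for the database. The function names are hypothetical, and the event is assumed to follow the Amazon SQS shape of a Records list with JSON bodies.

```python
import json


def apply_change(stock, change):
    """Shared logic: adjust the quantity for one store and product."""
    key = (change["store_id"], change["product_id"])
    stock[key] = stock.get(key, 0) + change["quantity_change"]


def nightly_batch(stock, lines):
    """Legacy entry point: cron hands over a whole file of JSON lines."""
    for line in lines:
        apply_change(stock, json.loads(line))


def event_handler(stock, event):
    """Serverless-style entry point (assumed SQS shape): runs as messages arrive."""
    for record in event["Records"]:
        apply_change(stock, json.loads(record["body"]))


messages = [
    json.dumps({"store_id": "s1", "product_id": "p1", "quantity_change": 10}),
    json.dumps({"store_id": "s1", "product_id": "p1", "quantity_change": -3}),
]

batch_stock, event_stock = {}, {}
nightly_batch(batch_stock, messages)
for message in messages:
    event_handler(event_stock, {"Records": [{"body": message}]})

print(batch_stock == event_stock)  # True
```

Keeping both entry points on one function lets a team run the old and new paths side by side and compare their totals before retiring the cron job.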

Sample Scenario: A retail chain utilized Claude Code to convert their self-hosted infrastructure to AWS Lambda functions. By prompting Claude Code with “Convert the batch job in /inventory/daily_reconciliation to a serverless function written in Python3,” they transformed cron-based automation into real-time updates. The transformation eliminated the 24-hour delay in inventory updates and enabled real-time stock checks across stores.

Scheduled Processing Script (Shell)

#1/bin/bash
# Cron: 02**/scripts/process_shipments.sh
# Partners upload CSV files via SFTP every 4 hours
sftp -b - $SFTP_USER@SSFTP_SERVER << EOF
cd /inbound
mget PARTNER_SHIPMENT_*. csv bye
EOF

# Process each file sequentially
for file in PARTNER_SHIPMENT_*. csv; do
•/process_shipment.pl §file
mv §file ./processed/
Done

Modernization to a Serverless Function (Python3):

# Converted AWS Lambda Function - Real-time inventory processing
import json
import boto3
from decimal import Decimal

def lambda_handler(event, context):
  """Process inventory changes in real-time as they occur"""
try:
for record in event['Records']:
      transaction = json.loads(record['body'])
      # Real-time inventory update with DynamoDB
      response = inventory_table.update_item(
        Key={
          'store_id': transaction['store_id'],
          'product_id': transaction['product_id']
        },
        UpdateExpression="SET qty_on_hand = qty_on_hand + :qty_change",
        ExpressionAttributeValues={
          ':qty_change': Decimal(str(transaction['quantity_change']))
        }
      )

# Real-time reorder alerts (no more waiting for nightly batch)
      if response['Attributes']['qty_on_hand'] <= response['Attributes']['reorder_point']:
          send_reorder_alert(response['Attributes'])

  except Exception as e:
    logger.error(f"Error processing inventory: {str(e)}")
    raise
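
The handler adds to a running quantity and re-raises on failure. If it is fed by a queue with at-least-once delivery, such as a standard SQS queue, a retried message would be counted twice. The sketch below shows one way to make the update idempotent by remembering what has already been applied. The transaction_id field and the class are hypothetical, and the in-memory set stands in for durable storage.

```python
class IdempotentInventory:
    """Hypothetical in-memory stand-in for the inventory table."""

    def __init__(self):
        self.qty_on_hand = {}
        self.applied = set()  # IDs of transactions that were already counted

    def apply(self, transaction):
        """Apply a change once; return False when it is a repeat delivery."""
        # Assumption: the producer gives each change a unique transaction_id.
        txn_id = transaction["transaction_id"]
        if txn_id in self.applied:
            return False
        key = (transaction["store_id"], transaction["product_id"])
        current = self.qty_on_hand.get(key, 0)
        self.qty_on_hand[key] = current + transaction["quantity_change"]
        self.applied.add(txn_id)
        return True


inventory = IdempotentInventory()
delivery = {
    "transaction_id": "t-1",
    "store_id": "s1",
    "product_id": "p1",
    "quantity_change": 5,
}
first = inventory.apply(delivery)
second = inventory.apply(delivery)  # Simulated redelivery of the same message
print(first, second, inventory.qty_on_hand[("s1", "p1")])  # True False 5
```

In a real table, recording the ID and updating the quantity would need to happen in one atomic write, otherwise a crash between the two steps reopens the same gap.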

Architecture transformation

Modern development teams use agentic coding solutions to break up monolithic applications into microservices that can be developed, deployed and scaled independently. This architectural transformation requires careful analysis of existing code to identify service boundaries, shared data dependencies and transaction boundaries.
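
One simple heuristic for this analysis is to group modules that write to the same tables, since splitting them apart would leave two services owning the same data. The sketch below computes those groups as connected components. The module and table names are hypothetical, and the heuristic is a starting point for discussion rather than a description of how Claude Code finds boundaries.

```python
def candidate_services(writes):
    """Group modules that share a written table, directly or transitively."""
    groups = []  # Pairs of (module names, table names); table sets never overlap
    for module, tables in writes.items():
        modules, owned = {module}, set(tables)
        untouched = []
        for group_modules, group_tables in groups:
            if group_tables & owned:
                # A shared table pulls both sides into one candidate service.
                modules |= group_modules
                owned |= group_tables
            else:
                untouched.append((group_modules, group_tables))
        groups = untouched + [(modules, owned)]
    return sorted(sorted(modules) for modules, _ in groups)


# Hypothetical output of a static scan: module name -> tables it writes.
writes = {
    "order_entry": {"orders"},
    "order_amend": {"orders", "order_audit"},
    "risk_calc": {"risk_limits"},
    "settlement": {"settlements"},
    "reconciliation": {"settlements"},
}

for service in candidate_services(writes):
    print(service)
```

If one table links nearly every module into a single group, that table is the shared data dependency to untangle first.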

Sample Scenario: A financial services firm used Claude Code to decompose its monolithic trading system into microservices. Claude Code analyzed millions of lines of code to identify natural service boundaries around order management, risk calculation and settlement processing. The decomposition enabled independent deployment of services, automatic scaling based on load patterns and fault isolation, so settlement failures no longer affect order placement.

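// Original Monolithic Trading System
import org.springframework.stereotype.Component;
import org.springframework.transaction.annotation.Transactional;

// Excerpt: the domain types, the helper methods and the db, currentPosition
// and settlementProcessor fields are defined elsewhere in the monolith
@Component
public class TradingSystemMonolith {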
  @Transactional
  public TradeResult executeTrade(TradeRequest request) {
    // Order validation mixed with risk checks
    if (!validateOrder(request)) {
      return TradeResult.rejected("Invalid order");
    }

    // Risk calculation embedded in order flow
    RiskMetrics risk = calculateRisk(request, currentPosition);
    if (risk.getVaR() > getAccountLimit(request.getAccountId())) {
      return TradeResult.rejected("Risk limit exceeded");
    }

    // Settlement logic intertwined with order execution
    Order order = new Order(request);
    db.insert("INSERT INTO orders VALUES (?)", order);

    // Synchronous settlement causing bottlenecks
    Settlement settlement = settlementProcessor.process(order);

    return TradeResult.success(order.getId());
  }
}

Decomposition from monolith to microservices:

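// Decomposed Order Management Microservice
import io.github.resilience4j.circuitbreaker.annotation.CircuitBreaker; // Assumption: Resilience4j
import org.springframework.http.ResponseEntity;
import org.springframework.web.bind.annotation.PostMapping;
import org.springframework.web.bind.annotation.RequestBody;
import org.springframework.web.bind.annotation.RequestMapping;
import org.springframework.web.bind.annotation.RestController;

@RestController
@RequestMapping("/api/v1/orders")
public class OrderService {

  // OrderRepository and EventPublisher are assumed application types
  private final OrderRepository orderRepository;
  private final EventPublisher eventPublisher;

  public OrderService(OrderRepository orderRepository, EventPublisher eventPublisher) {
    this.orderRepository = orderRepository;
    this.eventPublisher = eventPublisher;
  }
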
  @PostMapping
  @CircuitBreaker(name = "order-creation")
  public ResponseEntity<OrderResponse> createOrder(@RequestBody OrderRequest request) {
    // Focused solely on order management
    Order order = Order.builder()
      .accountId(request.getAccountId())
      .symbol(request.getSymbol())
      .quantity(request.getQuantity())
      .status(OrderStatus.PENDING_RISK_CHECK)
      .build();

    order = orderRepository.save(order);

    // Asynchronous event-driven communication
    eventPublisher.publish(new OrderCreatedEvent(order));

    return ResponseEntity.accepted().body(OrderResponse.from(order));
  }
}

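// Risk Calculation Microservice
import org.springframework.context.event.EventListener;
import org.springframework.scheduling.annotation.Async;
import org.springframework.stereotype.Service;

// Excerpt: performRiskAssessment and publishEvent are defined elsewhere
@Service
public class RiskService {
  // @EventListener only receives in-process events, so this assumes a message
  // broker consumer republishes OrderCreatedEvent inside this service
  @EventListener
  @Async // Takes effect only with @EnableAsync on a configuration class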
  public void handleOrderCreated(OrderCreatedEvent event) {
    // Independent risk calculation with its own data store
    RiskAssessment assessment = performRiskAssessment(event.getOrder());

    if (assessment.isApproved()) {
      publishEvent(new RiskApprovedEvent(event.getOrderId(), assessment));
    } else {
      publishEvent(new RiskRejectedEvent(event.getOrderId(), assessment));
    }
  }
}
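
To see how this event flow isolates faults, the sketch below wires order, risk and settlement handlers to a toy in-memory queue and makes settlement fail on purpose. The bus, the APPROVED and REJECTED statuses, the 1,000-unit risk limit and the dead-letter list are assumptions; a real deployment would use a message broker between separate processes.

```python
from collections import defaultdict, deque


class EventBus:
    """Hypothetical in-memory stand-in for a message broker."""

    def __init__(self):
        self.handlers = defaultdict(list)
        self.queue = deque()
        self.dead_letters = []

    def subscribe(self, topic, handler):
        self.handlers[topic].append(handler)

    def publish(self, topic, payload):
        # Enqueue only, so the publisher never waits on a consumer.
        self.queue.append((topic, payload))

    def drain(self):
        while self.queue:
            topic, payload = self.queue.popleft()
            for handler in self.handlers[topic]:
                try:
                    handler(payload)
                except Exception as exc:
                    # Park the failure for later inspection; other handlers still run.
                    self.dead_letters.append((topic, payload, str(exc)))


bus = EventBus()
orders = {}


def create_order(order_id, quantity):
    orders[order_id] = "PENDING_RISK_CHECK"
    bus.publish("OrderCreated", {"order_id": order_id, "quantity": quantity})


def assess_risk(event):
    # Assumed rule: reject anything above 1,000 units.
    approved = event["quantity"] <= 1000
    bus.publish("RiskApproved" if approved else "RiskRejected", event)


def mark_approved(event):
    orders[event["order_id"]] = "APPROVED"


def mark_rejected(event):
    orders[event["order_id"]] = "REJECTED"


def settle(event):
    raise RuntimeError("settlement unavailable")  # Simulated outage


bus.subscribe("OrderCreated", assess_risk)
bus.subscribe("RiskApproved", settle)
bus.subscribe("RiskApproved", mark_approved)
bus.subscribe("RiskRejected", mark_rejected)

create_order("o-1", 100)
create_order("o-2", 5000)
bus.drain()
print(orders)  # {'o-1': 'APPROVED', 'o-2': 'REJECTED'}
print(len(bus.dead_letters))  # 1
```

Both orders were placed and risk-checked even though settlement was down. The trade-off is eventual consistency: callers see PENDING_RISK_CHECK until the later events arrive.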

Integration modernization

Legacy integration patterns create significant maintenance burdens. Point-to-point integrations grow into complex webs of dependencies, while scheduled file transfers cannot keep up with real-time requirements. Modern integration architectures consolidate these connections behind managed API gateways that provide centralized security, monitoring and version management.
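
The three gateway responsibilities can be sketched in a few lines: every request passes one authentication check, is counted in one place and is routed by version. The class, API key, paths and handlers are hypothetical, and a managed gateway product would express the same ideas as configuration rather than code.

```python
from collections import Counter


class Gateway:
    """Hypothetical toy gateway for paths shaped like /api/<version>/<resource>."""

    def __init__(self, api_keys):
        self.api_keys = set(api_keys)
        self.routes = {}
        self.status_counts = Counter()

    def register(self, version, resource, handler):
        self.routes[(version, resource)] = handler

    def handle(self, path, api_key, body):
        status, payload = self._dispatch(path, api_key, body)
        self.status_counts[status] += 1  # Monitoring: count every response
        return status, payload

    def _dispatch(self, path, api_key, body):
        # Security: one check covers every backend.
        if api_key not in self.api_keys:
            return 401, {"error": "unauthorized"}
        parts = path.strip("/").split("/")
        if len(parts) != 3 or parts[0] != "api":
            return 404, {"error": "not found"}
        # Version management: v1 and v2 can point at different handlers.
        handler = self.routes.get((parts[1], parts[2]))
        if handler is None:
            return 404, {"error": "not found"}
        return 200, handler(body)


gateway = Gateway(api_keys=["partner-key"])
gateway.register("v1", "shipments", lambda body: {"version": 1, **body})
gateway.register("v2", "shipments", lambda body: {"version": 2, **body})

ok = gateway.handle("/api/v2/shipments", "partner-key", {"id": "s-1"})
denied = gateway.handle("/api/v2/shipments", "wrong-key", {"id": "s-1"})
print(ok[0], denied[0])  # 200 401
```

Adding a partner then means issuing a key instead of building another point-to-point link.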

Sample Scenario: A logistics company used Claude Code to turn its FTP-based partner integration system into a modern REST API platform, with prompts like “Convert this FTP-based file exchange protocol to a REST API design that supports real-time updates.” Structured validation reduced integration errors by 90%, WebSocket connections replaced FTP delays with real-time tracking, and a CSV batch upload endpoint maintained backward compatibility.

#!/bin/bash
# Original FTP-based Integration
# Partners upload CSV files to FTP every 4 hours
ftp -inv $FTP_SERVER << EOF
user $FTP_USER $FTP_PASS
cd /inbound
mget PARTNER_SHIPMENT_*.csv
bye
EOF

# Process each file sequentially
for file in PARTNER_SHIPMENT_*.csv; do
  ./process_shipment.pl "$file"  # No error handling
  mv "$file" ./processed/
done

Transformation from the legacy Bash integration to a REST API written in TypeScript:

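// Modern REST API Implementation
import { Router, Request, Response } from 'express'; // Assumption: Express with Multer
import multer from 'multer';

// Memory storage exposes the uploaded file as req.file.buffer
const upload = multer({ storage: multer.memoryStorage() });

// Excerpt: ShipmentSchema, eventBus, the middleware and helper methods, and the
// req.partner type augmentation are defined elsewhere
export class ShipmentAPIRouter {
  readonly router = Router();

  constructor() {
    this.setupRoutes();
  }

  private setupRoutes() {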
    // Real-time shipment creation with validation
    this.router.post('/api/v2/shipments',
      this.authenticate,
      this.validateRequest(ShipmentSchema),
      this.rateLimit,
      async (req: Request, res: Response) => {
        try {
          const shipment = await this.createShipment(req.body, req.partner);

          res.status(201).json({
            id: shipment.id,
            status: 'CREATED',
            trackingUrl: `https://track.logistics.com/${shipment.id}`,
            _links: {
              self: `/api/v2/shipments/${shipment.id}`,
              events: `/api/v2/shipments/${shipment.id}/events`
            }
          });

          // Real-time notifications
          this.eventBus.broadcast(shipment.id, {
            type: 'SHIPMENT_CREATED',
            timestamp: new Date().toISOString(),
            data: shipment
          });
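        } catch (error) {
          // The broadcast runs after the 201 is sent, so avoid responding twice
          if (res.headersSent) {
            console.error('Failed to broadcast shipment event', error);
            return;
          }
          this.handleError(error, res);
        }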
      }
    );

    // Backward compatibility endpoint
    this.router.post('/api/v2/shipments/batch',
      this.authenticate,
      upload.single('file'),
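      async (req: Request, res: Response) => {
        if (!req.file) {
          res.status(400).json({ error: 'A file upload is required' });
          return;
        }

        try {
          // Support legacy CSV format while providing modern API benefits
          const shipments: unknown[] = req.body.format === 'csv'
            ? await this.parseCSVFile(req.file)
            : JSON.parse(req.file.buffer.toString());

          // allSettled keeps one bad record from failing the whole batch
          const results = await Promise.allSettled(
            shipments.map(s => this.createShipment(s, req.partner))
          );

          res.status(207).json({
            total: results.length,
            successful: results.filter(r => r.status === 'fulfilled').length,
            failed: results.filter(r => r.status === 'rejected').length
          });
        } catch (error) {
          // Covers unreadable CSV and malformed JSON uploads
          this.handleError(error, res);
        }
      }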
    );
  }
}
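
The batch endpoint stays backward compatible by parsing CSV and JSON into the same records and reporting partial success. The sketch below isolates that idea and adds per-record error messages so partners can fix and resend only the failed rows. The reference and weight_kg fields, the validation rules and the errors list are hypothetical, since ShipmentSchema is not shown.

```python
import csv
import io
import json


def parse_batch(raw, fmt):
    """Turn either upload format into a list of dictionaries."""
    if fmt == "csv":
        return list(csv.DictReader(io.StringIO(raw)))
    return json.loads(raw)


def validate_shipment(record):
    """Assumed schema: a non-empty reference and a positive weight_kg."""
    if not record.get("reference"):
        raise ValueError("reference is required")
    try:
        weight = float(record["weight_kg"])  # CSV values arrive as strings
    except (KeyError, TypeError, ValueError):
        raise ValueError("weight_kg must be a number") from None
    if not weight > 0:
        raise ValueError("weight_kg must be positive")


def process_batch(raw, fmt):
    """Validate every record and summarize, without stopping at the first failure."""
    records = parse_batch(raw, fmt)
    errors = []
    for position, record in enumerate(records, start=1):
        try:
            validate_shipment(record)
        except ValueError as exc:
            errors.append({"record": position, "message": str(exc)})
    return {
        "total": len(records),
        "successful": len(records) - len(errors),
        "failed": len(errors),
        "errors": errors,
    }


csv_upload = "reference,weight_kg\nA-1,12.5\nA-2,heavy\n,3\n"
summary = process_batch(csv_upload, "csv")
print(summary["total"], summary["successful"], summary["failed"])  # 3 1 2
```

Since both formats share one validation path, a rule added for new API clients also applies to partners who still send CSV files.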