The rise of code modernization

Let’s explore what code modernization actually means for the teams living with legacy systems every day. It’s not about throwing away decades of refined business logic, which would be wasteful and risky. Instead, it’s about preserving that logic while deliberately changing how it is structured, deployed and maintained in your infrastructure.

You’ve probably seen “lift-and-shift” migrations that promise quick wins but really just relocate problems to fancier real estate (and at considerable cost). Real modernization goes deeper. It asks better questions: How can your architecture evolve? What tools would help your team work better? Which practices are holding you back?

The three pillars of code modernization

When teams successfully modernize their code, they tend to focus on three interconnected changes: how systems are structured, what technologies power them, and how people work with them. Here’s what we’ve learned:

Architecture transformation

Architecture transformation typically means moving from monolithic, on-prem structures to microservices and cloud-native patterns that provide flexibility and resilience. Once components can be scaled and deployed independently, teams can update customer-facing features without putting core transaction processing systems at risk. Development teams can also work more autonomously, with less of the release coordination a monolith requires, which speeds delivery and reduces the risk of conflicting changes.
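
One common way to make this move incrementally is a routing facade (often called the strangler fig pattern), which sends migrated features to new services and everything else to the monolith. Here’s a minimal sketch of the idea. The paths, the two handler functions and the RoutingFacade class are all hypothetical, and plain function calls stand in for network requests.

```python
from typing import Callable

Handler = Callable[[str], str]


def legacy_monolith(path: str) -> str:
    """Hypothetical stand-in for the existing system."""
    return f"monolith handled {path}"


def profile_service(path: str) -> str:
    """Hypothetical stand-in for a newly extracted microservice."""
    return f"profile-service handled {path}"


class RoutingFacade:
    """Hypothetical facade: unmigrated paths fall through to the monolith."""

    def __init__(self, fallback: Handler) -> None:
        self._fallback = fallback
        self._routes: dict[str, Handler] = {}

    def migrate(self, prefix: str, handler: Handler) -> None:
        self._routes[prefix] = handler

    def roll_back(self, prefix: str) -> None:
        self._routes.pop(prefix, None)

    def handle(self, path: str) -> str:
        # Check longer prefixes first so the most specific route wins.
        for prefix in sorted(self._routes, key=len, reverse=True):
            if path == prefix or path.startswith(prefix + "/"):
                return self._routes[prefix](path)
        return self._fallback(path)


facade = RoutingFacade(legacy_monolith)
facade.migrate("/profile", profile_service)
print(facade.handle("/profile/42"))      # profile-service handled /profile/42
print(facade.handle("/transactions/7"))  # monolith handled /transactions/7
```

The customer-facing profile feature moves on its own schedule while transaction processing stays untouched, and backing out the change means removing a single route.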

Resilience improves because failures can be isolated, so an issue in one service is less likely to cascade through the entire system. That isolation is not automatic: modern architectures rely on circuit breakers, retry logic and graceful degradation patterns to keep services available even when individual components fail. The result is a shift from brittle systems that need complete downtime for updates toward systems that can be updated piece by piece and that improve as teams learn from contained failures.
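
These three patterns are easiest to see working together. The following is a simplified, single-threaded sketch rather than a production library: the class and function names, the failure threshold, the cooldown and the backoff delay are all illustrative assumptions, as is treating ConnectionError as the only retryable failure.

```python
import time


class CircuitBreaker:
    """Hypothetical breaker: opens after `threshold` consecutive failures."""

    def __init__(self, threshold=3, cooldown=30.0, clock=time.monotonic):
        self.threshold, self.cooldown, self.clock = threshold, cooldown, clock
        self.failures = 0
        self.opened_at = None  # None means the circuit is closed

    def allow(self):
        if self.opened_at is None:
            return True
        # Once the cooldown has passed, permit a trial call (half-open).
        return self.clock() - self.opened_at >= self.cooldown

    def record_success(self):
        self.failures, self.opened_at = 0, None

    def record_failure(self):
        self.failures += 1
        if self.failures >= self.threshold:
            self.opened_at = self.clock()  # open, or reopen after a failed trial


def call_with_resilience(call, fallback, breaker, retries=2, base_delay=0.01):
    """Retry with exponential backoff, then degrade to a fallback answer."""
    for attempt in range(retries + 1):
        if not breaker.allow():
            break  # fail fast instead of hammering a struggling service
        try:
            result = call()
        except ConnectionError:  # assumed to be the transient failure type
            breaker.record_failure()
            if attempt < retries and breaker.allow():
                time.sleep(base_delay * 2 ** attempt)
        else:
            breaker.record_success()
            return result
    return fallback()


attempts = []


def failing_recommendations():
    """Hypothetical downstream service that is currently unreachable."""
    attempts.append(1)
    raise ConnectionError("service unavailable")


breaker = CircuitBreaker()
first = call_with_resilience(failing_recommendations, lambda: "bestsellers", breaker)
second = call_with_resilience(failing_recommendations, lambda: "bestsellers", breaker)
print(first, second, len(attempts))  # bestsellers bestsellers 3
```

The first request uses all three attempts and opens the circuit. The second never reaches the failing service, yet the caller still gets a usable, if less personalized, response.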

Technology stack modernization

Modernizing code usually means replacing outdated languages and frameworks with alternatives that support current development practices and attract strong engineers. The payoff shows up in performance, security and developer productivity. Modern runtimes offer features many legacy platforms lack: garbage collection removes whole classes of manual memory-management bugs, while just-in-time compilation and optimizations for current hardware can speed up workloads without hand-tuning. Exposure to known vulnerabilities also drops when a technology is actively maintained and its updates and patches are applied regularly.

The advantages of a modern technology stack extend well beyond the core language or framework. Rich libraries, comprehensive tooling and active communities accelerate development and reduce the need to build custom solutions for common problems. Organizations transitioning from C to Java gain access to thousands of open-source libraries, while those moving from proprietary systems to Python can draw on its data science and machine learning ecosystem.
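
A small illustration of why reusing a library beats a custom solution: parsing comma-separated records looks trivial until a field contains a comma. The sample record below is made up, and the hand-rolled version is a deliberately naive assumption about what such custom code might look like.

```python
import csv
import io

# Hypothetical record: account number, customer name, balance.
record = '1001,"Smith, Jane",250.00'

# Naive custom parser: splits on every comma, even inside quotes.
hand_rolled = record.split(",")

# The standard library's csv module respects quoted fields.
library_parsed = next(csv.reader(io.StringIO(record)))

print(hand_rolled)     # ['1001', '"Smith', ' Jane"', '250.00']
print(library_parsed)  # ['1001', 'Smith, Jane', '250.00']
```

The edge case is already handled in the maintained library, so your team doesn’t have to discover it in production.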

Development practice evolution

The third shift replaces waterfall release cycles with continuous integration and continuous deployment (CI/CD) pipelines, where automated tests catch issues before they reach production. Deployment frequency can rise from monthly or quarterly releases to multiple deployments per day, letting organizations respond quickly to market changes and customer feedback. Quality improves when that automated testing validates not just functionality but also performance, security and compliance requirements.
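
The gating logic of such a pipeline can be sketched as a list of checks that every build must pass before it deploys. Real pipelines are normally defined in a CI tool’s own configuration; here the Build fields, the 300 ms latency budget and the audit-logging rule are hypothetical placeholders for whatever your own gates measure.

```python
from dataclasses import dataclass


@dataclass(frozen=True)
class Build:
    """Hypothetical results collected from earlier automated test jobs."""
    tests_failed: int
    p95_latency_ms: float
    critical_vulnerabilities: int
    audit_logging_enabled: bool


# One gate per concern; all thresholds are illustrative assumptions.
GATES = [
    ("functionality", lambda b: b.tests_failed == 0),
    ("performance", lambda b: b.p95_latency_ms <= 300),
    ("security", lambda b: b.critical_vulnerabilities == 0),
    ("compliance", lambda b: b.audit_logging_enabled),
]


def run_pipeline(build: Build) -> str:
    """Stop at the first failing gate; deploy only if every gate passes."""
    for name, passes in GATES:
        if not passes(build):
            return f"blocked at {name}"
    return "deployed"


print(run_pipeline(Build(0, 180.0, 0, True)))  # deployed
print(run_pipeline(Build(0, 180.0, 1, True)))  # blocked at security
```

Because the same gates run on every change, releasing several times a day doesn’t depend on anyone remembering a checklist.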

Time to market shrinks as modern practices eliminate manual handoffs and reduce coordination overhead. Infrastructure as Code (IaC) keeps environments consistent from development through production, while GitOps makes changes to both code and infrastructure auditable and reversible by treating a Git repository as the source of truth. Together, these practices make experimentation safer and turn failure into a learning opportunity rather than a crisis.
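
Declarative IaC and GitOps tools generally work by comparing a declared state with what is actually running and then applying the difference. Here’s a toy sketch of that loop. The resource names, their settings and the plan and apply_plan helpers are hypothetical, and dictionaries stand in for both the Git commits and the live environment.

```python
def plan(desired: dict, actual: dict) -> list:
    """List the (action, resource) steps that move `actual` to `desired`."""
    steps = []
    for name in sorted(desired.keys() | actual.keys()):
        if name not in actual:
            steps.append(("create", name))
        elif name not in desired:
            steps.append(("delete", name))
        elif desired[name] != actual[name]:
            steps.append(("update", name))
    return steps


def apply_plan(steps: list, desired: dict, actual: dict) -> dict:
    """Return the new environment after carrying out each step."""
    result = dict(actual)
    for action, name in steps:
        if action == "delete":
            del result[name]
        else:
            result[name] = desired[name]
    return result


# Two hypothetical commits of the infrastructure definition.
commit_1 = {"web": {"replicas": 2}, "db": {"size": "small"}}
commit_2 = {"web": {"replicas": 4}, "db": {"size": "small"},
            "cache": {"size": "small"}}

rollout = plan(commit_2, commit_1)
live = apply_plan(rollout, commit_2, commit_1)
rollback = plan(commit_1, live)  # reverting is just targeting the older commit

print(rollout)   # [('create', 'cache'), ('update', 'web')]
print(rollback)  # [('delete', 'cache'), ('update', 'web')]
```

The plan doubles as a reviewable record of what will change. Stateful resources such as databases need more care in practice, since reverting their definition does not restore their data.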

Industries ripe for disruption

Several sectors remain heavily dependent on legacy systems, creating opportunities for innovative competitors to capture market share by offering superior digital experiences and operational efficiency.

Financial services

The financial services industry illustrates the acute challenges imposed by legacy system constraints. Many banks continue to rely on massive codebases processing trillions in daily transactions, yet these systems struggle to support the real-time processing capabilities that modern customers have come to expect. These legacy architectures can limit banks’ ability to offer instant payments, real-time fraud detection, and the personalized services that digital-native competitors provide as standard features.
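
To see what “real-time” demands of an architecture, consider one very simple fraud signal: a velocity check evaluated as each payment arrives instead of in an end-of-day run. This is a sketch of a single rule, not a fraud system. The VelocityCheck class, the limit of three payments and the 60-second window are assumptions, and events are assumed to arrive in time order.

```python
from collections import defaultdict, deque


class VelocityCheck:
    """Hypothetical rule: flag too many payments in a sliding time window."""

    def __init__(self, max_count: int = 3, window_s: float = 60.0) -> None:
        self.max_count = max_count  # illustrative limit
        self.window_s = window_s    # illustrative window, in seconds
        self._recent = defaultdict(deque)

    def is_suspicious(self, account: str, timestamp: float) -> bool:
        window = self._recent[account]
        window.append(timestamp)
        # Drop payments that have aged out of the window.
        while timestamp - window[0] > self.window_s:
            window.popleft()
        return len(window) > self.max_count


check = VelocityCheck()
flags = [check.is_suspicious("acct-1", t) for t in (0, 10, 20, 30, 200)]
print(flags)  # [False, False, False, True, False]
```

The fourth payment is flagged while it can still be held, whereas a batch job would only report it after the fact.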

Healthcare and pharma

The healthcare and pharmaceutical industries face particular challenges with aging drug development and clinical trial infrastructure. Speed to market can influence both patient outcomes and revenue measured in billions, and many organizations find that legacy systems limit their ability to compete. Older statistical computing environments built on SAS or other proprietary languages often lack the flexibility to incorporate modern AI/ML capabilities that could accelerate drug candidate identification or improve trial outcome predictions. Researchers also run into outdated technical limits, such as having to batch-process genomic data that contemporary systems can handle in real time.
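
The batch-versus-streaming difference can be sketched with a simple metric, the fraction of G and C bases across sequencing reads. The reads and both function names are made up for illustration, and real genomic pipelines are far more involved.

```python
from typing import Iterable, Iterator


def gc_fraction_batch(reads: list) -> float:
    """Batch style: needs the complete dataset before producing an answer."""
    bases = "".join(reads)
    return sum(base in "GC" for base in bases) / len(bases)


def gc_fraction_stream(reads: Iterable[str]) -> Iterator[float]:
    """Streaming style: yields a running result after each non-empty read."""
    gc = total = 0
    for read in reads:
        if not read:
            continue
        gc += sum(base in "GC" for base in read)
        total += len(read)
        yield gc / total


reads = ["GGCC", "ATAT", "GGGCCCGC"]  # hypothetical sample reads
print(gc_fraction_batch(reads))         # 0.75
print(list(gc_fraction_stream(reads)))  # [1.0, 0.5, 0.75]
```

Both versions reach the same final number, but the streaming one keeps only two counters and gives researchers interim results while data is still arriving.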

Retail

Retail highlights the tension between legacy infrastructure and modern customer expectations. Many retailers still operate inventory systems developed decades ago, a poor fit for today’s omnichannel environment, where customers expect seamless experiences across online, mobile and physical stores. When point-of-sale systems update inventory only through nightly batch processes, stock counts are stale for most of the day. That makes it hard to support services like buy-online-pickup-in-store, or to provide the real-time visibility that would save customers a trip for an item that is out of stock. Amazon and other digital-native retailers have set expectations for real-time visibility and channel integration that legacy systems often struggle to meet.
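
A minimal sketch makes the gap concrete. Both inventory classes and the SKU below are hypothetical, and the event-driven version is reduced to an in-memory update, leaving out the messaging and concurrency control a real system would need.

```python
class BatchInventory:
    """Hypothetical legacy model: sales are queued until the nightly job."""

    def __init__(self, stock: dict) -> None:
        self.stock = dict(stock)
        self._pending = []

    def record_sale(self, sku: str, qty: int) -> None:
        self._pending.append((sku, qty))

    def nightly_sync(self) -> None:
        for sku, qty in self._pending:
            self.stock[sku] -= qty
        self._pending.clear()


class EventDrivenInventory:
    """Hypothetical modern model: each sale updates stock as it happens."""

    def __init__(self, stock: dict) -> None:
        self.stock = dict(stock)

    def record_sale(self, sku: str, qty: int) -> None:
        self.stock[sku] -= qty


batch = BatchInventory({"sku-123": 1})
live = EventDrivenInventory({"sku-123": 1})
for inventory in (batch, live):
    inventory.record_sale("sku-123", 1)  # the last unit sells in the store

print(batch.stock["sku-123"], live.stock["sku-123"])  # 1 0
```

Until the nightly job runs, the batch system still shows one unit and would accept a pickup order it can’t fulfill.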

Manufacturing

Proprietary automation code in manufacturing creates vendor lock-in that prevents Industry 4.0 adoption and smart factory initiatives. Legacy systems designed for isolated production lines cannot integrate with modern enterprise planning and optimization tools that could reduce waste and improve efficiency. The inability to collect and analyze real-time production data prevents manufacturers from implementing predictive maintenance that could prevent costly downtime.
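
Once sensor data is available as a stream, even a basic check becomes possible. The sketch below uses a rolling z-score to flag unusual readings, which is simple anomaly detection and only a starting point for predictive maintenance. The vibration values, the five-reading window and the threshold of three standard deviations are all assumptions.

```python
from collections import deque
from statistics import mean, stdev


def flag_anomalies(readings, window=5, z_limit=3.0):
    """Hypothetical helper: return indices far outside the recent baseline."""
    history = deque(maxlen=window)  # keeps only the latest `window` readings
    flagged = []
    for index, value in enumerate(readings):
        if len(history) == window:
            spread = stdev(history)
            # Skip the test when the baseline has no variation to compare to.
            if spread > 0 and abs(value - mean(history)) / spread > z_limit:
                flagged.append(index)
        history.append(value)
    return flagged


vibration = [2.0, 2.1, 1.9, 2.0, 2.1, 2.0, 3.5]  # made-up sensor values
print(flag_anomalies(vibration))  # [6]
```

A flag like this could prompt an inspection before the machine fails, which isn’t an option if the readings never leave the production line.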