The ROI of code modernization

While the costs of modernization are often front-loaded and visible, the returns compound over time across several dimensions: faster development at greater scale, reduced risk, better knowledge preservation and financial gains.

Speed and scale

Development teams deliver features dramatically faster once freed from the constraints of legacy systems. Multi-month projects compress to weeks when the technical barriers that once required specialized knowledge and careful orchestration are removed. Modern programming languages, frameworks and architectures let organizations build applications that handle increased workloads more efficiently than their legacy counterparts, often with fewer resources and lower operational costs.

Risk reduction

Modern systems incorporate current security practices and receive regular updates from active vendor and open source communities, which better protects sensitive data and customer information from increasingly sophisticated cyber threats. High-availability architectures eliminate the single points of failure that plague legacy systems, where one failed component can bring down entire business operations for hours or days.
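
A little arithmetic shows why a single point of failure matters so much. The minimal sketch below assumes a hypothetical three-tier system (web, app and database), made-up availability figures, independent failures and instant failover. None of these numbers are measurements.

```python
import math

HOURS_PER_YEAR = 365 * 24


def series_availability(components: list[float]) -> float:
    """The system is up only when every component is up."""
    return math.prod(components)


def parallel_availability(replicas: list[float]) -> float:
    """The tier is down only when every replica is down at once."""
    # Assumption: replicas fail independently and failover is instant.
    return 1 - math.prod(1 - a for a in replicas)


def yearly_downtime_hours(availability: float) -> float:
    """Convert an availability fraction into expected downtime per year."""
    return (1 - availability) * HOURS_PER_YEAR


# Hypothetical availability figures, for illustration only.
web, app, db = 0.999, 0.999, 0.99

single_db = series_availability([web, app, db])
replicated_db = series_availability([web, app, parallel_availability([db, db])])

print(f"One database:  {yearly_downtime_hours(single_db):.1f} h/year")      # 104.9
print(f"Two databases: {yearly_downtime_hours(replicated_db):.1f} h/year")  # 18.4
```

Under these assumptions, adding one replica to the weakest tier cuts expected downtime from about 105 hours a year to about 18. Real replicas often share power, networking or software defects, so actual gains tend to be smaller than the independent-failure model suggests.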

Knowledge preservation

Claude Code and other agentic coding tools can generate documentation with the run of a single command or text prompt, providing new developers with the context they need to understand and maintain systems effectively. Using Claude Code, teams can extract institutional knowledge from your legacy codebase, create understandable documentation and then facilitate migration and Q&A through robust test suites. This process prevents the cycle from repeating, ensuring that codebases and the critical systems powered by them can easily migrate to more modern architectures.
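
One common way a test suite can capture institutional knowledge is characterization testing: record what the legacy code returns for a set of inputs, then require the rewrite to match. This is a minimal sketch of that technique, not output from Claude Code. The late-fee rule, function names and input values are all hypothetical.

```python
from itertools import product


def legacy_late_fee(balance_cents: int, days_late: int) -> int:
    """Hypothetical legacy rule with undocumented magic numbers."""
    fee = 0
    if days_late > 0:
        fee = balance_cents * 2 // 100
        if days_late > 30:
            fee = fee + 500
    if fee > 5000:
        fee = 5000
    return fee


# The hypothetical rewrite gives each magic number a name.
RATE_PERCENT = 2
SURCHARGE_AFTER_DAYS = 30
SURCHARGE_CENTS = 500
FEE_CAP_CENTS = 5000


def modern_late_fee(balance_cents: int, days_late: int) -> int:
    """Same rule, restated so that its intent is readable."""
    if days_late <= 0:
        return 0
    fee = balance_cents * RATE_PERCENT // 100
    if days_late > SURCHARGE_AFTER_DAYS:
        fee += SURCHARGE_CENTS
    return min(fee, FEE_CAP_CENTS)


def record_baseline(func, cases):
    """Map each input tuple to the output of the legacy function."""
    return {case: func(*case) for case in cases}


def find_regressions(func, baseline):
    """Return the inputs where func disagrees with the baseline."""
    return [case for case, expected in baseline.items() if func(*case) != expected]


# Inputs sit on both sides of each boundary (0/1 days, 30/31 days, the cap).
cases = list(product([0, 10_000, 400_000], [0, 1, 30, 31]))
baseline = record_baseline(legacy_late_fee, cases)
print(find_regressions(modern_late_fee, baseline))  # []
```

The baseline doubles as executable documentation of the old behavior. It also preserves any legacy bugs, so each recorded result still deserves review by someone who knows the business rule.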

Financial impact

Most significantly, code modernization can translate into financial gains. A recent Deloitte study suggests that companies that embrace digital transformation initiatives like code modernization have a 14% higher market value than those that don’t, while the Harvard Business Review argues that modern architectures increase company valuations by reducing technical risks. Lower maintenance costs and less need for specialized expertise also reduce operating expenses, freeing teams to devote more resources to innovation.
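
The trade-off between a front-loaded cost and recurring savings can be framed as a simple payback calculation. The sketch below assumes hypothetical dollar amounts and growth rates (they do not come from the studies cited), a flat monthly cost for the modern system and no discounting of future cash flows.

```python
from typing import Optional


def payback_month(
    upfront_cost: float,
    legacy_monthly: float,
    modern_monthly: float,
    legacy_growth: float = 0.0,
    horizon_months: int = 120,
) -> Optional[int]:
    """Return the first month when cumulative savings cover the upfront cost."""
    net = -upfront_cost
    legacy_cost = legacy_monthly
    for month in range(1, horizon_months + 1):
        # Savings are the legacy cost avoided minus the modern cost paid.
        net += legacy_cost - modern_monthly
        if net >= 0:
            return month
        # Assumption: legacy maintenance grows at a fixed monthly rate.
        legacy_cost *= 1 + legacy_growth
    return None  # No payback within the horizon.


# Hypothetical figures, for illustration only.
print(payback_month(600_000, 100_000, 70_000))        # 20
print(payback_month(600_000, 100_000, 70_000, 0.01))  # 16
```

With these inputs, the project pays for itself in 20 months if legacy costs stay flat and in 16 months if they grow 1% per month. A fuller model would also discount future savings and account for the period when both systems run in parallel.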