5 min read

Three trends blocking digital transformation

From cloud computing to generative AI, digital transformation has become an imperative for organizations seeking to remain competitive in a rapidly evolving technology landscape. Yet despite significant investments in the tools, platforms and talent to support these initiatives, many IT and engineering organizations struggle to achieve a tangible return on investment (ROI).

In this chapter, we examine three critical trends blocking digital transformation and what leaders can do about them.

Decreasing developer productivity

According to McKinsey, the average developer spends 17.3 hours each week dealing with technical debt, bad code and maintenance tasks like debugging and refactoring instead of building. This maintenance burden creates a vicious cycle: teams that are constantly fighting fires have little time to ship new features or address the underlying problems, so innovation becomes nearly impossible.

Developer burnout accelerates as talented engineers lose motivation working on outdated systems that offer little opportunity for professional growth or creative problem-solving. The psychological impact extends beyond individual contributors to entire teams, creating a culture of resignation where “that’s just how things work here” becomes the default response to systemic inefficiencies.
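
To put 17.3 hours in perspective, a rough back-of-the-envelope sketch can convert it into a share of the work week and an equivalent headcount. Only the 17.3-hour figure comes from the research cited here; the 40-hour week and the 50-person team are illustrative assumptions, and the function names are hypothetical.

```python
MAINTENANCE_HOURS = 17.3  # weekly average cited in the text
WORK_WEEK_HOURS = 40.0    # assumption: a nominal 40-hour week
TEAM_SIZE = 50            # assumption: a hypothetical engineering team


def maintenance_share(maintenance_hours: float, week_hours: float) -> float:
    """Fraction of the work week spent on maintenance instead of building."""
    return maintenance_hours / week_hours


def full_time_equivalents(team_size: int, share: float) -> float:
    """Number of full-time developers that share of time represents."""
    return team_size * share


share = maintenance_share(MAINTENANCE_HOURS, WORK_WEEK_HOURS)
fte = full_time_equivalents(TEAM_SIZE, share)

print(f"Share of week on maintenance: {share:.0%}")  # 43%
print(f"Full-time equivalents: {fte:.1f}")           # 21.6
```

Under these assumptions, a team of 50 would devote the equivalent of more than 21 full-time developers to maintenance. Substituting your own hours and headcount gives a first estimate for your organization.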

Talent acquisition and retention

As software technology evolves, expertise in older systems becomes increasingly scarce: fewer technical professionals are proficient in legacy programming languages and architectures. Meanwhile, recent computer science graduates have been trained on modern languages and cloud-native architectures, which makes positions that require legacy languages ever harder to fill.

Rising technical debt and security risks

According to a recent survey conducted by Protiviti, nearly 70% of organizations cite technical debt as a primary inhibitor of their ability to innovate. In specific industries, the numbers are starker, with 82% of biotechnology and 78% of financial services organizations citing technical debt as a blocker to new feature development.

Security vulnerabilities multiply as legacy systems stop receiving patches or updates from vendors who have long since moved on to newer technologies. Each unpatched vulnerability is a potential entry point for malicious actors, and legacy systems often lack the monitoring and security controls that modern architectures typically provide by default. Additionally, compliance requirements continue to evolve while legacy systems remain static, creating an ever-widening gap between what regulations demand and what those systems can deliver.

As a result of this debt, financial services organizations struggle to implement real-time fraud detection on batch-processing systems; healthcare providers cannot meet interoperability mandates with siloed databases; and retailers face customer data protection requirements that legacy architectures were never designed to support. Organizations find themselves trapped between the fear of change and the escalating risk of maintaining the status quo amid increasing cyber threats and regulatory scrutiny.
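
The fraud detection case shows why architecture, not just the detection rule, sets the limit. The following is a simplified sketch comparing how long a suspicious transaction waits before it is examined. The nightly 2:00 a.m. batch run, the one-second streaming delay, the sample timestamp and the function names are all hypothetical assumptions, and the batch job's own running time is ignored.

```python
from datetime import datetime, time, timedelta

BATCH_RUN = time(2, 0)               # assumption: one nightly job at 02:00
STREAM_DELAY = timedelta(seconds=1)  # assumption: per-event processing delay


def batch_checked_at(event: datetime) -> datetime:
    """A batch system first examines the event at the next scheduled run."""
    run = datetime.combine(event.date(), BATCH_RUN)
    return run if run >= event else run + timedelta(days=1)


def stream_checked_at(event: datetime) -> datetime:
    """A streaming system examines the event shortly after it occurs."""
    return event + STREAM_DELAY


transaction = datetime(2024, 1, 15, 9, 30)  # hypothetical suspicious payment
batch_wait = batch_checked_at(transaction) - transaction
stream_wait = stream_checked_at(transaction) - transaction

print(f"Batch wait:  {batch_wait}")   # 16:30:00
print(f"Stream wait: {stream_wait}")  # 0:00:01
```

In this sketch, even a perfect detection rule running on the nightly schedule could flag the payment only hours after it was made, too late to block it in real time.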

The root cause: legacy engineering practices

Across industries, decades-old architectural decisions continue to constrain digital transformation initiatives. Documentation is often lost over time through staff turnover and organizational changes, leaving critical business logic trapped in code that few understand and even fewer can modify safely. In many cases, the original designers and implementers have moved on, taking with them the contextual knowledge that made these systems comprehensible.

As a result, organizations develop a culture of fear around touching “working” systems, where the definition of “working” often means “we’re afraid to verify if it actually works correctly.” This paralysis manifests in risk-averse behavior where teams know change is necessary but fear the potential consequences of attempting it, leading to a status quo that becomes increasingly untenable.

There has to be a better way.